# Multi-Agent Research System

A multi-agent research system that coordinates specialized subagents to research any topic and generate comprehensive PDF reports with data visualizations.

## Quick Start

```bash
# Install dependencies
uv sync

# Set your API key
export ANTHROPIC_API_KEY="your-api-key"

# Run the agent
uv run python research_agent/agent.py
```

Then ask: "Research quantum computing developments in 2025"

## How It Works

1. The **Lead Agent** breaks your request into 2-4 subtopics
2. It spawns **Researcher** subagents in parallel to search the web
3. Each Researcher saves its findings to `files/research_notes/`
4. The Lead Agent spawns a **Data Analyst** to extract metrics and generate charts in `files/charts/`
5. The Lead Agent spawns a **Report Writer** to create the final PDF report in `files/reports/`
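
The ordering of these steps can be sketched in plain Python. This is only an illustration: `spawn` and `run_pipeline` are hypothetical names, and `spawn` stands in for the Lead Agent's `Task` tool by returning a label instead of doing real work.

```python
import asyncio


async def spawn(agent: str, task: str) -> str:
    """Hypothetical stand-in for the `Task` tool; returns a label only."""
    await asyncio.sleep(0)  # yield control, as a real subagent call would
    return f"{agent}: {task}"


async def run_pipeline(subtopics: list) -> list:
    """Hypothetical driver that mirrors the five steps."""
    if not 2 <= len(subtopics) <= 4:
        raise ValueError("expected 2-4 subtopics")

    # Steps 2-3: researchers run concurrently; gather waits for all of them
    notes = await asyncio.gather(*(spawn("Researcher", s) for s in subtopics))

    # Steps 4-5: awaited in sequence, so each starts after the previous finishes
    charts = await spawn("Data Analyst", "files/charts/")
    report = await spawn("Report Writer", "files/reports/")
    return [*notes, charts, report]


steps = asyncio.run(run_pipeline(["hardware", "algorithms"]))
```

Only the research step fans out. The later steps run one at a time because the charts need the notes and the report embeds the charts.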

## Agents

| Agent | Tools | Purpose |
|-------|-------|---------|
| **Lead Agent** | `Task` | Coordinates research, delegates to subagents |
| **Researcher** | `WebSearch`, `Write` | Gathers information from the web |
| **Data Analyst** | `Glob`, `Read`, `Bash`, `Write` | Extracts metrics, generates charts |
| **Report Writer** | `Skill`, `Write`, `Glob`, `Read`, `Bash` | Creates PDF reports with embedded visuals |
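
One way to read the table is as a per-agent allowlist. In this minimal sketch the tool names come from the table, while `AGENT_TOOLS`, `can_use`, and the lowercase agent keys are hypothetical names chosen for illustration.

```python
# Hypothetical allowlist; tool names are copied from the Agents table
AGENT_TOOLS = {
    "lead-agent": {"Task"},
    "researcher": {"WebSearch", "Write"},
    "data-analyst": {"Glob", "Read", "Bash", "Write"},
    "report-writer": {"Skill", "Write", "Glob", "Read", "Bash"},
}


def can_use(agent: str, tool: str) -> bool:
    """Hypothetical check: unknown agents get no tools."""
    return tool in AGENT_TOOLS.get(agent, set())
```

Because the Lead Agent has only `Task`, it cannot search or write files itself and has to delegate that work.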

## Slash Commands

| Command | Description |
|---------|-------------|
| `/research <topic>` | Start focused research on any topic |
| `/competitive-analysis <company>` | Analyze companies or products |
| `/market-trends <industry>` | Research industry trends |
| `/fact-check <claim>` | Verify claims and statements |
| `/summarize` | Summarize all current research findings |

## Example Queries

- "Research quantum computing developments"
- "What are current trends in renewable energy?"
- `/competitive-analysis Tesla`
- `/market-trends artificial intelligence`

## Output Structure

```
files/
├── research_notes/     # Markdown files from researchers
├── data/               # Data summaries from analyst
├── charts/             # PNG visualizations
└── reports/            # Final PDF reports

logs/
└── session_YYYYMMDD_HHMMSS/
    ├── transcript.txt      # Human-readable conversation
    └── tool_calls.jsonl    # Structured tool usage log
```
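
Since `YYYYMMDD_HHMMSS` is fixed-width, session directory names sort chronologically. The sketch below uses that to find the most recent run; `session_name` and `latest_session` are hypothetical helpers, not part of the project.

```python
from datetime import datetime
from pathlib import Path
from typing import Optional


def session_name(now: datetime) -> str:
    """Hypothetical helper: format a session_YYYYMMDD_HHMMSS name."""
    return now.strftime("session_%Y%m%d_%H%M%S")


def latest_session(logs_dir: Path) -> Optional[Path]:
    """Hypothetical helper: newest session directory, or None if there is none."""
    # Fixed-width timestamps make lexical order match chronological order
    sessions = sorted(p for p in logs_dir.glob("session_*") if p.is_dir())
    return sessions[-1] if sessions else None
```

After at least one run, `latest_session(Path("logs")) / "transcript.txt"` points at the newest transcript.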

## Subagent Tracking with Hooks

The system tracks all tool calls using SDK hooks.

### What Gets Tracked

- **Who**: Which agent (RESEARCHER-1, DATA-ANALYST-1, etc.)
- **What**: Tool name (WebSearch, Write, Bash, etc.)
- **When**: Timestamp
- **Input/Output**: Parameters and results

### How It Works

Hooks intercept every tool call before and after execution:

```python
hooks = Hooks(
    pre_tool_use=[tracker.pre_tool_use_hook],
    post_tool_use=[tracker.post_tool_use_hook]
)
```
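
A minimal sketch of what `tracker` could look like. The class name `ToolCallTracker` is hypothetical, and the callback signature `(input_data, tool_use_id, context)` and the `tool_name`, `tool_input`, and `tool_response` keys come from the SDK's hook payload. Agent attribution is left out here.

```python
import asyncio
from datetime import datetime, timezone


class ToolCallTracker:
    """Hypothetical tracker that keeps events in memory."""

    def __init__(self):
        self.events = []

    async def pre_tool_use_hook(self, input_data, tool_use_id, context):
        self.events.append({
            "event": "tool_call_start",
            "tool_use_id": tool_use_id,
            "tool_name": input_data["tool_name"],
            "tool_input": input_data.get("tool_input", {}),
            "timestamp": datetime.now(timezone.utc).isoformat(),
        })
        return {}

    async def post_tool_use_hook(self, input_data, tool_use_id, context):
        output = str(input_data.get("tool_response", ""))
        self.events.append({
            "event": "tool_call_complete",
            "tool_use_id": tool_use_id,
            "output_size": len(output),
        })
        return {}


async def demo():
    """Call both hooks by hand with made-up payloads."""
    tracker = ToolCallTracker()
    call = {"tool_name": "WebSearch", "tool_input": {"query": "qubits"}}
    await tracker.pre_tool_use_hook(call, "call_1", None)
    await tracker.post_tool_use_hook(
        {**call, "tool_response": "three results"}, "call_1", None
    )
    return tracker.events


events = asyncio.run(demo())
```

Storing `tool_use_id` on both events lets you pair a start with its completion even when parallel Researchers interleave their calls.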

The `parent_tool_use_id` field links each tool call to the subagent that made it:

- The Lead Agent spawns a Researcher via the `Task` tool, and that `Task` call gets an ID such as "task_123"
- Every tool call from that Researcher includes `parent_tool_use_id = "task_123"`
- Hooks look up this ID to identify which subagent made the call
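
That lookup can be sketched as a small registry. `SubagentRegistry`, its methods, and the `LEAD-AGENT` and `UNKNOWN` labels are hypothetical, and treating a missing parent ID as a Lead Agent call is an assumption.

```python
from collections import Counter
from typing import Optional


class SubagentRegistry:
    """Hypothetical map from a `Task` call ID to a label like RESEARCHER-1."""

    def __init__(self):
        self._counts = Counter()  # subagents spawned so far, per type
        self._labels = {}         # Task call ID -> label

    def register_spawn(self, task_id: str, agent_type: str) -> str:
        """Record a new subagent when the Lead Agent calls `Task`."""
        self._counts[agent_type] += 1
        label = f"{agent_type.upper()}-{self._counts[agent_type]}"
        self._labels[task_id] = label
        return label

    def agent_for(self, parent_tool_use_id: Optional[str]) -> str:
        """Resolve the agent behind a tool call."""
        if parent_tool_use_id is None:
            return "LEAD-AGENT"  # assumption: top-level calls have no parent
        return self._labels.get(parent_tool_use_id, "UNKNOWN")


registry = SubagentRegistry()
registry.register_spawn("task_123", "researcher")
print(registry.agent_for("task_123"))  # RESEARCHER-1
```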

### Log Output

**transcript.txt** - Human-readable:
```
[RESEARCHER-1] → WebSearch
    Input: query='quantum computing 2025'
[DATA-ANALYST-1] → Bash
    Input: python matplotlib chart generation
```
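
A sketch of a formatter that reproduces the `WebSearch` entry by rendering inputs as `key=value` pairs. `format_entry` is a hypothetical name, and the `Bash` entry above is summarized differently.

```python
def format_entry(agent_id: str, tool_name: str, tool_input: dict) -> str:
    """Hypothetical formatter for one transcript entry."""
    # This sketch shows each input as key=repr(value), comma-separated
    args = ", ".join(f"{key}={value!r}" for key, value in tool_input.items())
    return f"[{agent_id}] → {tool_name}\n    Input: {args}"


entry = format_entry("RESEARCHER-1", "WebSearch", {"query": "quantum computing 2025"})
```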

**tool_calls.jsonl** - Structured JSON, one event object per line:
```json
{"event":"tool_call_start","agent_id":"RESEARCHER-1","tool_name":"WebSearch",...}
{"event":"tool_call_complete","success":true,"output_size":15234}
```
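
The file can be processed line by line. This sketch counts calls per agent and tool and tallies failed completions, using only the fields shown in the sample. It assumes each real line is a complete JSON object (the `...` in the sample marks omitted fields); `summarize_log` is a hypothetical helper.

```python
import json
from collections import Counter
from pathlib import Path


def summarize_log(path: Path):
    """Hypothetical helper: return (calls per (agent, tool), failure count)."""
    calls = Counter()
    failures = 0
    with path.open(encoding="utf-8") as log:
        for line in log:
            if not line.strip():
                continue  # skip blank lines
            event = json.loads(line)  # assumes one complete JSON object per line
            if event["event"] == "tool_call_start":
                calls[(event["agent_id"], event["tool_name"])] += 1
            elif event["event"] == "tool_call_complete" and not event["success"]:
                failures += 1
    return calls, failures
```

Pass it the path to a session's `tool_calls.jsonl`; `calls.most_common()` then lists the busiest agent and tool pairs first.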
